# Retrieval Augmented Generation with Contextual Embeddings

Learn how to improve retrieval augmented generation (RAG) performance with contextual embeddings, a technique that adds relevant context to each chunk before the chunk is embedded.
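
The snippet below is a minimal sketch of the idea, not the code from `guide.ipynb`. It shows how a chunk that never names its subject can match a query more closely once context is attached before embedding. All function names and the sample text are hypothetical. To keep the example dependency-free, a bag-of-words count vector stands in for a real embedding model, and the document's first line stands in for generated context. Placing the context in front of the chunk is also an assumption.

```python
import math
import re
from collections import Counter
from typing import Callable


def embed(text: str) -> Counter:
    """Hypothetical stand-in for an embedding model: lowercase token counts."""
    return Counter(re.findall(r"[a-z0-9]+", text.lower()))


def cosine(a: Counter, b: Counter) -> float:
    """Cosine similarity between two sparse count vectors."""
    dot = sum(count * b[token] for token, count in a.items())
    norm_a = math.sqrt(sum(v * v for v in a.values()))
    norm_b = math.sqrt(sum(v * v for v in b.values()))
    return dot / (norm_a * norm_b) if norm_a and norm_b else 0.0


def title_context(document: str, chunk: str) -> str:
    """Hypothetical context generator: ignores the chunk, returns the first line."""
    return document.splitlines()[0]


def contextualize(
    document: str,
    chunks: list[str],
    make_context: Callable[[str, str], str],
) -> list[str]:
    """Assumption: context is prepended to each chunk before embedding."""
    return [f"{make_context(document, chunk)}\n\n{chunk}" for chunk in chunks]


# Hypothetical sample data: the chunk alone does not mention the company.
document = "Acme Corp 2023 annual report\nRevenue grew 3% over the prior year."
chunks = ["Revenue grew 3% over the prior year."]
query = embed("Acme Corp revenue")

plain_score = cosine(query, embed(chunks[0]))
contextual_chunks = contextualize(document, chunks, title_context)
contextual_score = cosine(query, embed(contextual_chunks[0]))

print(f"plain: {plain_score:.2f}")            # plain: 0.22
print(f"contextual: {contextual_score:.2f}")  # contextual: 0.50
```

Because `make_context` receives both the full document and the chunk, it could be swapped for a function that asks a language model to describe where the chunk fits in the document, without changing the rest of the sketch.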

## Contents

- `guide.ipynb`: Main tutorial notebook
- `data/`: Data files for examples and testing
- `evaluation/`: Evaluation scripts using Promptfoo

For evaluation instructions, see `evaluation/README.md`.
